---
name: digest
description: Generate a daily or weekly digest of activity across all connected sources. Use when catching up after time away, starting the day and wanting a summary of mentions and action items, or reviewing a week's decisions and document updates grouped by project.
argument-hint: "[--daily | --weekly | --since <date>]"
---

# Digest Command

> If you see unfamiliar placeholders or need to check which tools are connected, see [CONNECTORS.md](../../CONNECTORS.md).

Scan recent activity across all connected sources and generate a structured digest of action items, decisions, mentions, and updates.

## Instructions

### 1. Parse Flags

Determine the time window from the user's input:

- `--daily` — Last 24 hours (default if no flag specified)
- `--weekly` — Last 7 days

The user may also set a custom start date with `--since <date>`:
- `--since yesterday`
- `--since Monday`
- `--since 2025-01-20`

### 2. Check Available Sources

Identify which MCP sources are connected (same approach as the search command):

- **~~chat** — channels, DMs, mentions
- **~~email** — inbox, sent, threads
- **~~cloud storage** — recently modified docs shared with user
- **~~project tracker** — tasks assigned, completed, commented on
- **~~CRM** — opportunity updates, account activity
- **~~knowledge base** — recently updated wiki pages

If no sources are connected, guide the user:
```
To generate a digest, you'll need at least one source connected.
Check your MCP settings to add ~~chat, ~~email, ~~cloud storage, or other tools.
```
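
A minimal sketch of this check, assuming the connected MCP sources have already been mapped to their placeholder categories. The function `check_sources` and its `connected` argument are hypothetical.

```python
from typing import Optional

# Source categories in the order listed in this step.
KNOWN_SOURCES = ["~~chat", "~~email", "~~cloud storage",
                 "~~project tracker", "~~CRM", "~~knowledge base"]

SETUP_MESSAGE = (
    "To generate a digest, you'll need at least one source connected.\n"
    "Check your MCP settings to add ~~chat, ~~email, ~~cloud storage, "
    "or other tools."
)


def check_sources(connected: set[str]) -> tuple[list[str], Optional[str]]:
    """Hypothetical helper: return (sources to scan, setup message or None)."""
    # Assumption: `connected` holds placeholder category names.
    sources = [name for name in KNOWN_SOURCES if name in connected]
    return sources, (None if sources else SETUP_MESSAGE)
```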

### 3. Gather Activity from Each Source

Query only the sources found in step 2, and limit each query to the time window from step 1.

**~~chat:**
- Search for messages mentioning the user (`to:me`)
- Check channels the user is in for recent activity
- Look for threads the user participated in
- Identify new messages in key channels

**~~email:**
- Search recent inbox messages
- Identify threads with new replies
- Flag emails with action items or questions directed at the user

**~~cloud storage:**
- Find documents recently modified or shared with the user
- Note new comments on docs the user owns or collaborates on

**~~project tracker:**
- Find new or updated tasks assigned to the user
- Find tasks the user follows that others have completed
- Note comments on tasks the user is involved with

**~~CRM:**
- Find opportunity stage changes
- Note new activities logged on accounts the user owns
- Find updated contacts or accounts

**~~knowledge base:**
- Find recently updated documents in relevant collections
- Note new documents created in watched areas
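
Each source returns data in its own shape, so one workable approach is to convert every result into a shared record before filtering by time. In this sketch the `Activity` record, its fields, and `in_window` are all assumptions, not part of any connector's API.

```python
from dataclasses import dataclass
from datetime import datetime


@dataclass(frozen=True)
class Activity:
    """Hypothetical common shape for a result from any source."""
    source: str        # placeholder name, e.g. "~~chat"
    author: str
    text: str
    timestamp: datetime


def in_window(items: list[Activity], start: datetime,
              end: datetime) -> list[Activity]:
    """Hypothetical helper: keep items in [start, end], newest first."""
    kept = [item for item in items if start <= item.timestamp <= end]
    return sorted(kept, key=lambda item: item.timestamp, reverse=True)
```

With a shared record, the later steps (categorizing, grouping, deduplicating) need no source-specific logic, while `source` is still available for attribution.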

### 4. Identify Key Items

From all gathered activity, extract and categorize:

**Action Items:**
- Direct requests made to the user ("Can you...", "Please...", "@user")
- Tasks assigned or due soon
- Questions awaiting the user's response
- Review requests

**Decisions:**
- Conclusions reached in threads or emails
- Approvals or rejections
- Policy or direction changes

**Mentions:**
- Messages or comments that mention or reference the user
- Discussions about the user's projects or areas

**Updates:**
- Status changes on projects the user follows
- Document updates in the user's domain
- Completed items the user was waiting on
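
As a rough first pass, these four categories can be approximated with a keyword heuristic. The function `categorize`, the keyword lists, and the priority order are assumptions. As in the list above, an `@user` tag counts as a direct request, so it is an action item rather than a mention.

```python
import re

# Assumed cue words; extend them to fit the team's vocabulary.
REQUEST = re.compile(r"\b(can you|could you|please)\b", re.IGNORECASE)
DECISION = re.compile(r"\b(decided|chose|agreed|approved|rejected)\b",
                      re.IGNORECASE)


def categorize(text: str, handle: str, sent_to_user: bool = False) -> str:
    """Hypothetical helper: return the first matching category."""
    # The trailing \b stops "@sam" from matching "@samantha".
    tagged = re.search(rf"@{re.escape(handle)}\b", text, re.IGNORECASE)
    named = re.search(rf"\b{re.escape(handle)}\b", text, re.IGNORECASE)
    is_request = REQUEST.search(text) or text.rstrip().endswith("?")
    if tagged or ((named or sent_to_user) and is_request):
        return "action_item"
    if DECISION.search(text):
        return "decision"
    if named:
        return "mention"
    return "update"  # assumption: anything left over is an update
```

Keywords miss context such as due dates or a question that was already answered, so treat the result as a hint and confirm it against the full thread.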

### 5. Group by Topic

Organize the digest by topic, project, or theme rather than by source. Merge related activity across sources:

```
## Project Aurora
- ~~chat: Design review thread concluded — team chose Option B (#design, Tuesday)
- ~~email: Sarah sent updated spec incorporating feedback (Wednesday)
- ~~cloud storage: "Aurora API Spec v3" updated by Sarah (Wednesday)
- ~~project tracker: 3 tasks moved to In Progress, 2 completed

## Budget Planning
- ~~email: Finance team requesting Q2 projections by Friday
- ~~chat: Todd shared template in #finance (Monday)
- ~~cloud storage: "Q2 Budget Template" shared with you (Monday)
```
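
One simple way to build these groups is keyword matching against a known list of projects. This is a sketch: `group_by_topic`, the item dictionary shape, the keyword map, and the `Other` fallback group are all assumptions.

```python
from collections import defaultdict


def group_by_topic(items: list[dict],
                   topics: dict[str, list[str]]) -> dict[str, list[str]]:
    """Hypothetical helper: map each topic to its attributed bullet lines."""
    groups = defaultdict(list)
    for item in items:  # assumed shape: {"source": str, "text": str}
        text = item["text"].lower()
        # The first topic with a matching keyword wins; "Other" is the fallback.
        topic = next(
            (name for name, keywords in topics.items()
             if any(word.lower() in text for word in keywords)),
            "Other",
        )
        groups[topic].append(f"- {item['source']}: {item['text']}")
    return dict(groups)
```

For example, a map such as `{"Project Aurora": ["aurora"], "Budget Planning": ["budget", "q2"]}` sends items from any source to the same heading. Items that never name their project (like a reply deep in a thread) need surrounding context to be placed correctly.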

### 6. Format the Digest

Structure the output clearly:

```
# [Daily/Weekly] Digest — [Date or Date Range]

Sources scanned: ~~chat, ~~email, ~~cloud storage, [others]

## Action Items (X items)
- [ ] [Action item 1] — from [person], [source] ([date])
- [ ] [Action item 2] — from [person], [source] ([date])

## Decisions Made
- [Decision 1] — [context] ([source], [date])
- [Decision 2] — [context] ([source], [date])

## [Topic/Project Group 1]
[Activity summary with source attribution]

## [Topic/Project Group 2]
[Activity summary with source attribution]

## Mentions
- [Mention context] — [source] ([date])

## Documents Updated
- [Doc name] — [who modified, what changed] ([date])
```
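
The template above can be sketched as a small renderer that fixes the section order. The name `render_digest` and its parameters are hypothetical. It assumes each entry is already formatted with its attribution and that empty sections are omitted.

```python
DASH = "\u2014"  # the dash used in the template's title line


def render_digest(kind: str, date_range: str, sources: list[str],
                  actions: list[str], decisions: list[str],
                  topics: dict[str, list[str]], mentions: list[str],
                  docs: list[str]) -> str:
    """Hypothetical helper: render the digest with action items first."""
    lines = [f"# {kind} Digest {DASH} {date_range}", "",
             "Sources scanned: " + ", ".join(sources)]
    sections = [
        (f"Action Items ({len(actions)} items)",
         [f"- [ ] {action}" for action in actions]),
        ("Decisions Made", [f"- {decision}" for decision in decisions]),
        *topics.items(),  # topic bodies are assumed to be finished lines
        ("Mentions", [f"- {mention}" for mention in mentions]),
        ("Documents Updated", [f"- {doc}" for doc in docs]),
    ]
    for title, body in sections:
        if body:  # assumption: skip sections with no content
            lines += ["", f"## {title}", *body]
    return "\n".join(lines)
```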

### 7. Handle Unavailable Sources

If any source fails or is unreachable, include a note in the digest:
```
Note: Could not reach [source name] for this digest.
The following sources were included: [list of successful sources].
```

Do not let one failed source prevent the digest from being generated. Produce the best digest possible from available sources.
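
A minimal sketch of this rule isolates each source in its own `try` block. The `fetchers` mapping (source name to a zero-argument callable) stands in for the real MCP calls, and `gather` and `unavailable_note` are hypothetical names.

```python
from typing import Callable


def gather(fetchers: dict[str, Callable[[], list]]
           ) -> tuple[list, list[str], list[str]]:
    """Hypothetical helper: return (items, reached sources, failed sources)."""
    items, reached, failed = [], [], []
    for name, fetch in fetchers.items():
        try:
            result = list(fetch())  # stand-in for a real source query
        except Exception:  # broad on purpose: one failure must not stop the rest
            failed.append(name)
        else:
            items.extend(result)
            reached.append(name)
    return items, reached, failed


def unavailable_note(reached: list[str], failed: list[str]) -> str:
    """Hypothetical helper: build the note, or "" when nothing failed."""
    if not failed:
        return ""
    return (f"Note: Could not reach {', '.join(failed)} for this digest.\n"
            f"The following sources were included: {', '.join(reached)}.")
```

Tracking reached and failed sources separately also supplies the "Sources scanned" line and the source count for the summary.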

### 8. Summary Stats

End with a quick summary:
```
---
[X] action items · [Y] decisions · [Z] mentions · [W] doc updates
Across [N] sources · Covering [time range]
```
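
A short sketch of the footer above. The helpers `count` and `summary_stats` are hypothetical, and using the singular form for a count of one is an assumption beyond the template.

```python
def count(n: int, noun: str) -> str:
    """Hypothetical helper: pluralize with a plain "s" unless n is 1."""
    return f"{n} {noun}" if n == 1 else f"{n} {noun}s"


def summary_stats(actions: int, decisions: int, mentions: int,
                  doc_updates: int, sources: int, time_range: str) -> str:
    """Hypothetical helper: build the three-line digest footer."""
    totals = " · ".join([
        count(actions, "action item"),
        count(decisions, "decision"),
        count(mentions, "mention"),
        count(doc_updates, "doc update"),
    ])
    scope = f"Across {count(sources, 'source')} · Covering {time_range}"
    return "\n".join(["---", totals, scope])
```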

## Notes

- Default to `--daily` if no flag is specified
- Group by topic/project, not by source — users care about what happened, not where it happened
- Always list action items first, since they are the items that need something from the user
- Deduplicate cross-source activity (the same decision in ~~chat and ~~email is one entry)
- For weekly digests, prioritize significance over completeness — highlight what matters, skip noise
- If the user has a memory system (CLAUDE.md), use it to resolve people's names and project references
- Include enough context in each item that the user can decide whether to dig deeper without clicking through
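
The deduplication note can be sketched with Jaccard similarity over word sets, which is one possible technique rather than a prescribed one. The function names, the item shape, and the `0.6` threshold are assumptions.

```python
import re


def tokens(text: str) -> set[str]:
    """Hypothetical helper: lowercase alphanumeric words in the text."""
    return set(re.findall(r"[a-z0-9]+", text.lower()))


def jaccard(a: set[str], b: set[str]) -> float:
    """Shared words divided by total distinct words."""
    union = a | b
    return len(a & b) / len(union) if union else 0.0


def deduplicate(items: list[dict], threshold: float = 0.6) -> list[dict]:
    """Hypothetical helper: merge near-identical items, keeping every source."""
    merged = []
    for item in items:  # assumed shape: {"source": str, "text": str}
        words = tokens(item["text"])
        for entry in merged:
            if jaccard(words, tokens(entry["text"])) >= threshold:
                if item["source"] not in entry["sources"]:
                    entry["sources"].append(item["source"])
                break
        else:  # no similar entry found: start a new one
            merged.append({"text": item["text"], "sources": [item["source"]]})
    return merged
```

Keeping a list of sources on the merged entry preserves attribution. Word overlap ignores meaning, so two items that differ only in "Option A" versus "Option B" can be merged by mistake; check merged decisions before presenting them.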
