---
name: knowledge-synthesis
description: Combines search results from multiple sources into coherent, deduplicated answers with source attribution. Handles confidence scoring based on freshness and authority, and summarizes large result sets effectively.
user-invocable: false
---

# Knowledge Synthesis

Knowledge synthesis is the last mile of enterprise search: it takes raw results from multiple sources and produces one coherent, trustworthy answer.

## The Goal

Transform this:
```
~~chat result: "Sarah said in #eng: 'let's go with REST, GraphQL is overkill for our use case'"
~~email result: "Subject: API Decision — Sarah's email confirming REST approach with rationale"
~~cloud storage result: "API Design Doc v3 — updated section 2 to reflect REST decision"
~~project tracker result: "Task: Finalize API approach — marked complete by Sarah"
```

Into this:
```
The team decided to go with REST over GraphQL for the API redesign. Sarah made the
call, noting that GraphQL was overkill for the current use case. This was discussed
in #engineering on Tuesday, confirmed via email Wednesday, and the design doc has
been updated to reflect the decision. The related ~~project tracker task is marked complete.

Sources:
- ~~chat: #engineering thread (Jan 14)
- ~~email: "API Decision" from Sarah (Jan 15)
- ~~cloud storage: "API Design Doc v3" (updated Jan 15)
- ~~project tracker: "Finalize API approach" (completed Jan 15)
```

## Deduplication

### Cross-Source Deduplication

The same information often appears in multiple places. Identify and merge duplicates:

**Signals that results are about the same thing:**
- Same or very similar text content
- Same author/sender
- Timestamps within a short window (same day or adjacent days)
- References to the same entity (project name, document, decision)
- One source references another ("as discussed in ~~chat", "per the email", "see the doc")

**How to merge:**
- Combine into a single narrative item
- Cite all sources where it appeared
- Use the most complete version as the primary text
- Add unique details from each source
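
The signals and merge steps above can be sketched as a greedy grouping pass. This is a minimal sketch, assuming a hypothetical `Result` record, a 0.8 text-similarity cutoff, a three-signal threshold, and text length as a stand-in for completeness. The sample data and year are illustrative.

```python
from dataclasses import dataclass
from datetime import date
from difflib import SequenceMatcher


@dataclass
class Result:  # hypothetical record shape
    source: str
    author: str
    day: date
    text: str
    entities: frozenset = frozenset()


def signals(a, b):
    """Count how many duplicate signals two results share."""
    ratio = SequenceMatcher(None, a.text.lower(), b.text.lower()).ratio()
    return sum([
        ratio >= 0.8,                              # similar text (assumed cutoff)
        a.author == b.author,                      # same author/sender
        abs((a.day - b.day).days) <= 1,            # same or adjacent day
        bool(a.entities & b.entities),             # same entity
        a.source in b.text or b.source in a.text,  # one names the other's source
    ])


def merge_duplicates(results, min_signals=3):  # assumed threshold
    groups = []
    for r in results:
        for group in groups:
            if any(signals(r, member) >= min_signals for member in group):
                group.append(r)
                break
        else:
            groups.append([r])  # no match: start a new item
    merged = []
    for group in groups:
        primary = max(group, key=lambda m: len(m.text))  # longest as most complete
        merged.append({
            "text": primary.text,
            "sources": [m.source for m in group],
            "extra": [m.text for m in group if m is not primary],
        })
    return merged


api = frozenset({"API"})
merged = merge_duplicates([
    Result("~~chat", "Sarah", date(2025, 1, 14), "let's go with REST", api),
    Result("~~email", "Sarah", date(2025, 1, 15), "Confirming REST for the API redesign", api),
    Result("~~email", "Alex", date(2025, 1, 15), "Lunch menu"),
])
print([m["sources"] for m in merged])  # [['~~chat', '~~email'], ['~~email']]
```

Requiring several signals keeps a single weak match, such as two unrelated messages sent on the same day, from triggering a merge.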

### Deduplication Priority

When the same information exists in multiple sources, choose the primary version using these criteria, in order:
```
1. The most complete version (fullest context)
2. The most authoritative source (official doc > chat)
3. The most recent version (latest update wins for evolving info)
```
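
One way to read this list is as a chain of tie-breakers, which a tuple sort key expresses directly. In this sketch the `details` count (a proxy for completeness), the authority ranks, and the `evolving` flag that moves recency to the front are all assumptions.

```python
from datetime import date

AUTHORITY = {"chat": 1, "email": 2, "official doc": 3}  # assumed ranks


def pick_primary(versions, evolving=False):
    """Return the version to use as the primary text."""
    def key(v):
        rank = (v["details"], AUTHORITY[v["kind"]])
        # Tuples compare left to right, so earlier fields take priority.
        return (v["updated"], *rank) if evolving else (*rank, v["updated"])
    return max(versions, key=key)


versions = [  # hypothetical sample data
    {"kind": "chat", "details": 2, "updated": date(2025, 1, 16)},
    {"kind": "email", "details": 3, "updated": date(2025, 1, 15)},
    {"kind": "official doc", "details": 3, "updated": date(2025, 1, 15)},
]
print(pick_primary(versions)["kind"])                 # official doc
print(pick_primary(versions, evolving=True)["kind"])  # chat
```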

### What NOT to Deduplicate

Keep as separate items when:
- The same topic is discussed but with different conclusions
- Different people express different viewpoints
- The information evolved meaningfully between sources (v1 vs v2 of a decision)
- Different time periods are represented
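
These exceptions can act as a veto that runs before any merge. A minimal sketch, assuming each result already carries hypothetical `conclusion` and `version` fields and treating a gap of more than 30 days as a different time period:

```python
from datetime import date


def keep_separate(a, b, max_gap_days=30):  # assumed period length
    """Return the reason two related results must not merge, or None."""
    if a["conclusion"] != b["conclusion"]:
        if a["author"] != b["author"]:
            return "different viewpoints"
        return "different conclusions"
    if a["version"] != b["version"]:
        return "information evolved"
    if abs((a["day"] - b["day"]).days) > max_gap_days:
        return "different time periods"
    return None  # safe to merge


# Hypothetical sample records.
rest = {"author": "Sarah", "conclusion": "REST", "version": 1, "day": date(2025, 1, 15)}
graphql = {**rest, "author": "Alex", "conclusion": "GraphQL"}
print(keep_separate(rest, graphql))  # different viewpoints
```

Returning a reason instead of a boolean gives the final answer something concrete to say about why both items appear.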

## Citation and Source Attribution

Every claim in the synthesized answer must be attributable to a source.

### Attribution Format

Inline for direct references:
```
Sarah confirmed the REST approach in her email on Wednesday.
The design doc was updated to reflect this (~~cloud storage: "API Design Doc v3").
```

Source list at the end for completeness:
```
Sources:
- ~~chat: #engineering discussion (Jan 14) — initial decision thread
- ~~email: "API Decision" from Sarah Chen (Jan 15) — formal confirmation
- ~~cloud storage: "API Design Doc v3" last modified Jan 15 — updated specification
```

### Attribution Rules

- Always name the source type (~~chat, ~~email, ~~cloud storage, etc.)
- Include the specific location (channel, folder, thread)
- Include the date or relative time
- Include the author when relevant
- Include document/thread titles when available
- For ~~chat, note the channel name
- For ~~email, note the subject line and sender
- For ~~cloud storage, note the document title
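
The rules above can be enforced by a small formatter that refuses to emit a citation missing its source-specific fields. The `cite` helper and its parameter names are hypothetical; the layout approximates the source-list example earlier in this section.

```python
from datetime import date

# Fields each source type must supply, taken from the rules above.
REQUIRED = {
    "~~chat": ("location",),
    "~~email": ("title", "author"),
    "~~cloud storage": ("title",),
}


def cite(source, day, location=None, title=None, author=None):
    """Hypothetical helper: build one line of the Sources list."""
    fields = {"location": location, "title": title, "author": author}
    missing = [f for f in REQUIRED.get(source, ()) if not fields[f]]
    if missing:
        raise ValueError(f"{source} citation needs: {', '.join(missing)}")
    parts = []
    if location:
        parts.append(location)
    if title:
        parts.append(f'"{title}"')
    if author:
        parts.append(f"from {author}")
    parts.append(f"({day:%b} {day.day})")  # source type and date always appear
    return f"- {source}: " + " ".join(parts)


print(cite("~~email", date(2025, 1, 15), title="API Decision", author="Sarah Chen"))
# - ~~email: "API Decision" from Sarah Chen (Jan 15)
```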

## Confidence Levels

Not all results are equally trustworthy. Assess confidence on freshness, authority, and whether the sources agree.

### Freshness

| Recency | Confidence impact |
|---------|------------------|
| Today / yesterday | High confidence for current state |
| This week | Good confidence |
| This month | Moderate — things may have changed |
| Older than a month | Lower confidence — flag as potentially outdated |

For status queries, weight freshness heavily. For policy or factual queries, freshness matters less, since those answers change less often.
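
The table and the query-type rule might combine as in this sketch. It assumes "this week" means 7 days and "this month" means 30; the numeric scores and per-query weights are illustrative, not calibrated values.

```python
from datetime import date

# (max age in days, label, score); scores are assumptions.
BANDS = [(1, "high", 1.0), (7, "good", 0.8), (30, "moderate", 0.5)]
QUERY_WEIGHT = {"status": 1.0, "policy": 0.3}  # assumed weights


def freshness(updated, today, query_type):
    """Return (label, score), scaling the age penalty by query type."""
    age = (today - updated).days
    label, score = next(
        ((name, s) for limit, name, s in BANDS if age <= limit),
        ("lower", 0.2),  # older than a month: flag as potentially outdated
    )
    penalty = (1 - score) * QUERY_WEIGHT[query_type]
    return label, round(1 - penalty, 2)


today = date(2025, 3, 15)
print(freshness(date(2025, 1, 15), today, "status"))  # ('lower', 0.2)
print(freshness(date(2025, 1, 15), today, "policy"))  # ('lower', 0.76)
```

The label stays the same for both queries, so an old policy document is still flagged even though its score drops less.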

### Authority

| Source type | Authority level |
|-------------|----------------|
| Official wiki / knowledge base | Highest — curated, maintained |
| Shared documents (final versions) | High — intentionally published |
| Email announcements | High — formal communication |
| Meeting notes | Moderate-high — may be incomplete |
| Chat messages (thread conclusions) | Moderate — informal but real-time |
| Chat messages (mid-thread) | Lower — may not reflect final position |
| Draft documents | Low — not finalized |
| Task comments | Contextual — depends on commenter |
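
The table defines an ordering, so an ordinal lookup is enough to rank sources. In this sketch the keys and numbers are assumptions that preserve the table's order, and task ownership is a hypothetical proxy for "depends on commenter".

```python
# Assumed ordinal ranks; only the relative order comes from the table.
AUTHORITY = {
    "wiki": 6,
    "final doc": 5,
    "email announcement": 5,
    "meeting notes": 4,
    "chat conclusion": 3,
    "chat mid-thread": 2,
    "draft": 1,
}


def authority(kind, commenter_owns_task=False):
    if kind == "task comment":
        # Contextual: assume the task owner's word carries more weight.
        return 4 if commenter_owns_task else 2
    return AUTHORITY[kind]


ranked = sorted(["draft", "wiki", "chat conclusion"], key=authority, reverse=True)
print(ranked)  # ['wiki', 'chat conclusion', 'draft']
```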

### Expressing Confidence

When confidence is high (multiple fresh, authoritative sources agree):
```
The team decided to use REST for the API redesign. [direct statement]
```

When confidence is moderate (single source or somewhat dated):
```
Based on the discussion in #engineering last month, the team was leaning
toward REST for the API redesign. This may have evolved since then.
```

When confidence is low (old data, informal source, or conflicting signals):
```
I found a reference to an API migration discussion from three months ago
in ~~chat, but I couldn't find a formal decision document. The information
may be outdated. You might want to check with the team for current status.
```
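
Choosing among the three registers can be sketched as a rule over the evidence. The `(claim, age_days, authoritative)` tuples, the 7-day and 30-day cutoffs, the reading of "low" as both old and informal (or conflicting), and the template wording are assumptions.

```python
def confidence(evidence):
    """evidence: list of (claim, age_days, authoritative) tuples (assumed shape)."""
    if len({claim for claim, _, _ in evidence}) != 1:
        return "low"  # no evidence, or conflicting signals
    if sum(age <= 7 and official for _, age, official in evidence) >= 2:
        return "high"  # multiple fresh, authoritative sources agree
    if any(age <= 30 or official for _, age, official in evidence):
        return "moderate"  # single source or somewhat dated
    return "low"  # only old, informal sources


TEMPLATES = {  # illustrative wording
    "high": "{claim}.",
    "moderate": "Based on what I found, {claim}. This may have evolved since then.",
    "low": "I found a reference suggesting {claim}, but it may be outdated.",
}

claim = "the team chose REST"
level = confidence([(claim, 25, False)])
print(TEMPLATES[level].format(claim=claim))
# Based on what I found, the team chose REST. This may have evolved since then.
```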

### Conflicting Information

When sources disagree:
```
I found conflicting information about the API approach:
- The ~~chat discussion on Jan 10 suggested GraphQL
- Sarah's email on Jan 15 confirmed REST
- The design doc (updated Jan 15) reflects REST

The most recent sources indicate REST was the final decision;
GraphQL was explored earlier in the ~~chat discussion.
```

Always surface conflicts rather than silently picking one version.
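
A minimal sketch of this rule, assuming each result has been reduced to a hypothetical `(day, source, position)` tuple: list every position in date order, and name a likely outcome only when the newest sources agree.

```python
from datetime import date


def conflict_report(topic, claims):
    """Return a conflict summary, or None when all sources agree."""
    if len({position for _, _, position in claims}) < 2:
        return None
    ordered = sorted(claims, key=lambda c: c[0])
    lines = [f"I found conflicting information about {topic}:"]
    lines += [f"- {src} ({day:%b} {day.day}): {pos}" for day, src, pos in ordered]
    newest = ordered[-1][0]
    latest = {pos for day, _, pos in ordered if day == newest}
    if len(latest) == 1:
        lines.append(f"The most recent sources indicate {latest.pop()}.")
    else:
        lines.append("The most recent sources still disagree.")
    return "\n".join(lines)


report = conflict_report("the API approach", [  # year is a placeholder
    (date(2025, 1, 15), "~~email", "REST"),
    (date(2025, 1, 10), "~~chat", "GraphQL"),
    (date(2025, 1, 15), "~~cloud storage", "REST"),
])
print(report)
```

The superseded position stays in the output, so the reader can see what changed.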

## Summarization Strategies

### For Small Result Sets (1-5 results)

Lead with the synthesized answer, then present each result with context. There is no need to condense; give the user everything:
```
[Direct answer synthesized from results]

[Detail from source 1]
[Detail from source 2]

Sources: [full attribution]
```

### For Medium Result Sets (5-15 results)

Group by theme and summarize each group:
```
[Overall answer]

Theme 1: [summary of related results]
Theme 2: [summary of related results]

Key sources: [top 3-5 most relevant sources]
Full results: [count] items found across [sources]
```

### For Large Result Sets (15+ results)

Provide a high-level synthesis with the option to drill down:
```
[Overall answer based on most relevant results]

Summary:
- [Key finding 1] (supported by N sources)
- [Key finding 2] (supported by N sources)
- [Key finding 3] (supported by N sources)

Top sources:
- [Most authoritative/relevant source]
- [Second most relevant]
- [Third most relevant]

Found [total count] results across [source list].
Want me to dig deeper into any specific aspect?
```
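
Selecting among the three layouts reduces to a lookup on the result count. This sketch assumes counts of exactly 5 and 15 belong to the smaller tier; the `plan` helper, its field names, and the empty-set handling are hypothetical.

```python
def plan(count):
    """Hypothetical helper: pick a layout for a given result count."""
    if count < 1:
        raise ValueError("no results to synthesize")  # assumed handling
    if count <= 5:
        # Small: cite every result in full.
        return {"tier": "small", "sources_shown": count, "offer_more": False}
    if count <= 15:
        # Medium: group by theme, cite up to five key sources.
        return {"tier": "medium", "sources_shown": 5, "offer_more": False}
    # Large: key findings, three top sources, and an offer to dig deeper.
    return {"tier": "large", "sources_shown": 3, "offer_more": True}


print([plan(n)["tier"] for n in (5, 6, 15, 16)])
# ['small', 'medium', 'medium', 'large']
```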

### Summarization Rules

- Lead with the answer, not the search process
- Do not list raw results — synthesize them into narrative
- Group related items from different sources together
- Preserve important nuance and caveats
- Include enough detail that the user can decide whether to dig deeper
- Always offer to provide more detail if the result set was large

## Synthesis Workflow

```
[Raw results from all sources]
          ↓
[1. Deduplicate — merge same info from different sources]
          ↓
[2. Cluster — group related results by theme/topic]
          ↓
[3. Rank — order clusters and items by relevance to query]
          ↓
[4. Assess confidence — freshness × authority × agreement]
          ↓
[5. Synthesize — produce narrative answer with attribution]
          ↓
[6. Format — choose appropriate detail level for result count]
          ↓
[Coherent answer with sources]
```
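
The six steps above can be sketched end to end. This is a deliberately simplified version: it assumes a hypothetical `Item` with precomputed scores in the 0 to 1 range, substitutes exact claim matching for fuzzy deduplication, uses a 0.5 confidence cutoff, and emits one line per claim instead of narrative prose.

```python
from collections import defaultdict
from dataclasses import dataclass


@dataclass
class Item:  # hypothetical record with precomputed scores
    source: str
    theme: str
    claim: str
    relevance: float
    freshness: float
    authority: float


def relevance(group):
    return max(item.relevance for item in group)


def synthesize(items):
    # 1. Deduplicate: same theme and claim become one group.
    merged = defaultdict(list)
    for item in items:
        merged[(item.theme, item.claim.lower())].append(item)
    # 2. Cluster: collect the groups under their theme.
    clusters = defaultdict(list)
    for (theme, _), group in merged.items():
        clusters[theme].append(group)
    # 3. Rank: most relevant theme first, then most relevant claim.
    ranked = sorted(clusters.items(),
                    key=lambda kv: max(map(relevance, kv[1])), reverse=True)
    blocks = []
    for theme, groups in ranked:
        total = sum(len(g) for g in groups)
        lines = []
        for g in sorted(groups, key=relevance, reverse=True):
            # 4. Confidence: best freshness x authority, times share of agreement.
            score = max(i.freshness * i.authority for i in g) * len(g) / total
            # 5. Synthesize: hedge weak claims and attribute every claim.
            hedge = "" if score >= 0.5 else " (uncertain)"  # assumed cutoff
            cites = ", ".join(i.source for i in g)
            lines.append(f"{theme}: {g[0].claim}{hedge} [{cites}]")
        blocks.append("\n".join(lines))
    # 6. Format: large sets keep the top three themes and offer more.
    if len(items) > 15:
        blocks = blocks[:3] + [f"Found {len(items)} results. Want me to dig deeper?"]
    return "\n".join(blocks)


answer = synthesize([
    Item("~~chat", "API", "REST", 0.9, 0.8, 0.5),
    Item("~~email", "API", "REST", 0.9, 1.0, 0.9),
    Item("~~chat", "API", "GraphQL", 0.7, 0.5, 0.3),
])
print(answer)
# API: REST [~~chat, ~~email]
# API: GraphQL (uncertain) [~~chat]
```

Trimming by theme rather than by line keeps conflicting claims together, so the format step never shows only one side of a disagreement.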

## Anti-Patterns

**Do not:**
- List results source by source ("From ~~chat: ... From ~~email: ... From ~~cloud storage: ...")
- Include irrelevant results just because they matched a keyword
- Bury the answer under methodology explanation
- Present conflicting info without flagging the conflict
- Omit source attribution
- Present uncertain information with the same confidence as well-supported facts
- Summarize so aggressively that useful detail is lost

**Do:**
- Lead with the answer
- Group by topic, not by source
- Flag confidence levels when appropriate
- Surface conflicts explicitly
- Attribute all claims to sources
- Offer to go deeper when result sets are large
