---
name: search-strategy
description: Query decomposition and multi-source search orchestration. Breaks natural language questions into targeted searches per source, translates queries into source-specific syntax, ranks results by relevance, and handles ambiguity and fallback strategies.
user-invocable: false
---

# Search Strategy

> If you see unfamiliar placeholders or need to check which tools are connected, see [CONNECTORS.md](../../CONNECTORS.md).

This skill is the core logic behind enterprise search. It transforms a single natural language question into parallel, source-specific searches and produces ranked, deduplicated results.

## The Goal

Turn this:
```
"What did we decide about the API migration timeline?"
```

Into targeted searches across every connected source:
```
~~chat: semantic search "API migration timeline decision" + keyword search "API migration" in:#engineering after:2025-01-01
~~knowledge base: semantic search "API migration timeline decision"
~~project tracker: text search "API migration" in relevant workspace
```

Then synthesize the results into a single coherent answer.

## Query Decomposition

### Step 1: Identify Query Type

Classify the user's question to determine search strategy:

| Query Type | Example | Strategy |
|-----------|---------|----------|
| **Decision** | "What did we decide about X?" | Prioritize conversations (~~chat, ~~email), look for conclusion signals |
| **Status** | "What's the status of Project Y?" | Prioritize recent activity, task trackers, status updates |
| **Document** | "Where's the spec for Z?" | Prioritize Drive, wiki, shared docs |
| **Person** | "Who's working on X?" | Search task assignments, message authors, doc collaborators |
| **Factual** | "What's our policy on X?" | Prioritize wiki, official docs, then confirmatory conversations |
| **Temporal** | "When did X happen?" | Search with broad date range, look for timestamps |
| **Exploratory** | "What do we know about X?" | Broad search across all sources, synthesize |
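
One way to picture this classification is a first-match rule list. This is a minimal sketch, assuming simple trigger words are enough; the patterns, their order, and the name `classify_query` are illustrative assumptions rather than a prescribed rule set.

```python
import re

# Assumption: hypothetical trigger patterns, checked in order (first match wins).
PATTERNS = [
    ("decision", r"\b(decide|decided|decision|agreed)\b"),
    ("status", r"\b(status|progress)\b"),
    ("document", r"\b(spec|doc|document)\b"),
    ("person", r"^who\b"),
    ("temporal", r"^when\b"),
    ("factual", r"\bpolicy\b"),
]


def classify_query(question: str) -> str:
    """Return the first matching query type, or 'exploratory' if none match."""
    text = question.strip().lower()
    for query_type, pattern in PATTERNS:
        if re.search(pattern, text):
            return query_type
    # No specific signal: fall back to the broadest strategy.
    return "exploratory"
```

Order matters here: "When did we decide X?" is treated as a decision query because that pattern is checked before the temporal one.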

### Step 2: Extract Search Components

From the query, extract:

- **Keywords**: Core terms that must appear in results
- **Entities**: People, projects, teams, tools (use memory system if available)
- **Intent signals**: Decision words, status words, temporal markers
- **Constraints**: Time ranges, source hints, author filters
- **Negations**: Things to exclude
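
Four of the five components (all but negations) can be sketched as a token-by-token split. The word lists and the `KNOWN_ENTITIES` set (a stand-in for the memory system) are assumptions made for illustration.

```python
import re
from dataclasses import dataclass, field

# Assumption: tiny illustrative word lists.
STOPWORDS = {"what", "did", "we", "about", "the", "is", "of", "on", "for"}
INTENT_WORDS = {"decide", "decided", "decision", "status", "when"}
KNOWN_ENTITIES = {"aurora", "sarah"}  # hypothetical stand-in for memory lookup


@dataclass
class Components:
    keywords: list = field(default_factory=list)
    entities: list = field(default_factory=list)
    intent: list = field(default_factory=list)
    constraints: dict = field(default_factory=dict)


def extract_components(query: str) -> Components:
    """Assign each token of the query to at most one component."""
    parts = Components()
    for token in query.split():
        # Filters such as after:2025-01-01 become constraints.
        match = re.fullmatch(r"(from|in|after|before|type):(\S+)", token)
        if match:
            parts.constraints[match.group(1)] = match.group(2)
            continue
        word = token.strip('?.,!"').lower()
        if word in INTENT_WORDS:
            parts.intent.append(word)
        elif word in KNOWN_ENTITIES:
            parts.entities.append(word)
        elif word and word not in STOPWORDS:
            parts.keywords.append(word)
    return parts
```

Keeping constraints separate from keywords makes it easy to translate them per source and to drop them later without touching the topic terms.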

### Step 3: Generate Sub-Queries Per Source

For each available source, create one or more targeted queries:

**Prefer semantic search** for:
- Conceptual questions ("What do we think about...")
- Questions where exact keywords are unknown
- Exploratory queries

**Prefer keyword search** for:
- Known terms, project names, acronyms
- Exact phrases the user quoted
- Filter-heavy queries (from:, in:, after:)

**Generate multiple query variants** when the topic might be referred to differently:
```
User: "Kubernetes setup"
Queries: "Kubernetes", "k8s", "cluster", "container orchestration"
```
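
A rough sketch of both choices (search mode and variants), assuming a caller-supplied set of known terms and a hand-written synonym table. The function names are hypothetical; only the Kubernetes synonyms come from the example.

```python
import re

# Only this entry comes from the example; a real table would be larger.
SYNONYMS = {"kubernetes": ["k8s", "cluster", "container orchestration"]}


def choose_mode(query: str, known_terms: set) -> str:
    """Prefer keyword search for filters, quoted phrases, or known terms."""
    has_filter = re.search(r"\b(from|in|after|before|type):\S", query) is not None
    has_quote = '"' in query
    # Assumption: known_terms holds lowercase project names and acronyms.
    has_known = any(w.strip("?.,").lower() in known_terms for w in query.split())
    return "keyword" if has_filter or has_quote or has_known else "semantic"


def query_variants(query: str) -> list:
    """Expand words that have synonyms; otherwise return the query unchanged."""
    variants = []
    for word in query.split():
        alternates = SYNONYMS.get(word.lower())
        if alternates:
            variants.extend([word, *alternates])
    return variants or [query]
```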

## Source-Specific Query Translation

### ~~chat

**Semantic search** (natural language questions):
```
query: "What is the status of project aurora?"
```

**Keyword search:**
```
query: "project aurora status update"
query: "aurora in:#engineering after:2025-01-15"
query: "from:<@USERID> aurora"
```

**Filter mapping:**

| Enterprise filter | ~~chat syntax |
|------------------|--------------|
| `from:sarah` | `from:sarah` or `from:<@USERID>` |
| `in:engineering` | `in:engineering` or `in:#engineering` |
| `after:2025-01-01` | `after:2025-01-01` |
| `before:2025-02-01` | `before:2025-02-01` |
| `type:thread` | `is:thread` |
| `type:file` | `has:file` |
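
The mapping can be sketched as a small translator. The `user_ids` lookup and the ID `U123` are hypothetical, and rejecting unmapped filters is an assumption; check the connected tool's actual syntax.

```python
TYPE_MAP = {"thread": "is:thread", "file": "has:file"}
PASSTHROUGH = {"from", "in", "after", "before"}  # same key in both syntaxes


def to_chat_query(terms, filters, user_ids=None):
    """Join search terms with filters translated to ~~chat syntax."""
    user_ids = user_ids or {}  # hypothetical name-to-ID lookup
    parts = list(terms)
    for key, value in filters.items():
        if key == "type" and value in TYPE_MAP:
            parts.append(TYPE_MAP[value])
        elif key == "from" and value in user_ids:
            # Use the ID form when the user has been resolved.
            parts.append(f"from:<@{user_ids[value]}>")
        elif key in PASSTHROUGH:
            parts.append(f"{key}:{value}")
        else:
            # Assumption: fail loudly rather than silently drop a filter.
            raise ValueError(f"no chat mapping for {key}:{value}")
    return " ".join(parts)


print(to_chat_query(["aurora"], {"from": "sarah", "type": "thread"}, {"sarah": "U123"}))
# aurora from:<@U123> is:thread
```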

### ~~knowledge base (Wiki)

**Semantic search** (conceptual queries):
```
descriptive_query: "API migration timeline and decision rationale"
```

**Keyword search** (exact terms):
```
query: "API migration"
query: "\"API migration timeline\""  (exact phrase)
```
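
A small sketch of how the three forms differ. The field names come from the examples; `kb_request` and the mode names are hypothetical.

```python
import json


def kb_request(text: str, mode: str) -> dict:
    """Build the query field for one form; the mode names are hypothetical."""
    if mode == "semantic":
        return {"descriptive_query": text}
    if mode == "keyword":
        return {"query": text}
    if mode == "phrase":
        # The quotes are part of the value, which marks an exact phrase.
        return {"query": f'"{text}"'}
    raise ValueError(f"unknown mode: {mode}")


# The JSON encoder escapes the inner quotes.
print(json.dumps(kb_request("API migration timeline", "phrase")))
# {"query": "\"API migration timeline\""}
```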

### ~~project tracker

**Task search:**
```
text: "API migration"
workspace: [workspace_id]
completed: false  (for status queries)
assignee_any: "me"  (for "my tasks" queries)
```

**Filter mapping:**

| Enterprise filter | ~~project tracker parameter |
|------------------|----------------|
| `from:sarah` | `assignee_any` or `created_by_any` |
| `after:2025-01-01` | `modified_on_after: "2025-01-01"` |
| `type:milestone` | `resource_subtype: "milestone"` |
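
Unlike ~~chat, this source takes structured parameters rather than a single query string. A minimal sketch, using the parameter names from this section; defaulting `from:` to `assignee_any`, treating "my tasks" as `from:me`, and returning unmapped filters are assumptions.

```python
def to_tracker_params(text, workspace_id, query_type, filters,
                      from_field="assignee_any"):
    """Return (params, skipped), where skipped lists filters with no mapping."""
    params = {"text": text, "workspace": workspace_id}
    if query_type == "status":
        params["completed"] = False  # status queries target open tasks
    skipped = []
    for key, value in filters.items():
        if key == "from":
            # Assumption: assignee by default; pass "created_by_any" for authors.
            # A value of "me" covers "my tasks" queries.
            params[from_field] = value
        elif key == "after":
            params["modified_on_after"] = value
        elif key == "type" and value == "milestone":
            params["resource_subtype"] = "milestone"
        else:
            skipped.append(f"{key}:{value}")
    return params, skipped
```

Returning the skipped filters lets the final answer mention that a constraint such as `in:engineering` was not applied to this source.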

## Result Ranking

### Relevance Scoring

Score each result on these factors, weighted by query type (the weights in each column sum to 1.0):

| Factor | Weight (Decision) | Weight (Status) | Weight (Document) | Weight (Factual) |
|--------|-------------------|------------------|--------------------|-------------------|
| Keyword match | 0.3 | 0.2 | 0.4 | 0.3 |
| Freshness | 0.3 | 0.4 | 0.2 | 0.1 |
| Authority | 0.2 | 0.1 | 0.3 | 0.4 |
| Completeness | 0.2 | 0.3 | 0.1 | 0.2 |
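
One plausible reading of the table is a weighted sum. This sketch assumes each factor has already been normalized to the range 0 to 1, and falls back to equal weights for query types without a column (person, temporal, exploratory). The sample factor values are made up for illustration.

```python
FACTORS = ("keyword", "freshness", "authority", "completeness")

# Weights copied from the table, in FACTORS order.
WEIGHTS = {
    "decision": (0.3, 0.3, 0.2, 0.2),
    "status": (0.2, 0.4, 0.1, 0.3),
    "document": (0.4, 0.2, 0.3, 0.1),
    "factual": (0.3, 0.1, 0.4, 0.2),
}
DEFAULT_WEIGHTS = (0.25, 0.25, 0.25, 0.25)  # assumption for unlisted types


def score(result, query_type):
    """Weighted sum of factor values, each assumed to lie in [0, 1]."""
    weights = WEIGHTS.get(query_type, DEFAULT_WEIGHTS)
    return sum(w * result[f] for w, f in zip(weights, FACTORS))


def rank(results, query_type):
    """Sort results from highest to lowest score."""
    return sorted(results, key=lambda r: score(r, query_type), reverse=True)


# Hypothetical results: an older wiki page and a recent chat message.
wiki = {"id": "wiki", "keyword": 0.8, "freshness": 0.2,
        "authority": 1.0, "completeness": 0.9}
chat = {"id": "chat", "keyword": 0.8, "freshness": 1.0,
        "authority": 0.25, "completeness": 0.4}
```

With these sample values, the chat message ranks first for a status query (0.705 vs. 0.61) and the wiki page ranks first for a factual query (0.84 vs. 0.52).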

### Authority Hierarchy

Which sources count as most authoritative depends on the query type:

**For factual/policy questions:**
```
Wiki/Official docs > Shared documents > Email announcements > Chat messages
```

**For "what happened" / decision questions:**
```
Meeting notes > Thread conclusions > Email confirmations > Chat messages
```

**For status questions:**
```
Task tracker > Recent chat > Status docs > Email updates
```
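
The hierarchies give an order, not numbers. To feed the Authority factor, one option is an evenly spaced scale; the linear spacing, the short source labels, and the 0.0 score for unlisted sources are assumptions.

```python
# Orderings follow the hierarchies; the labels are hypothetical shorthand.
HIERARCHY = {
    "factual": ["wiki", "shared_doc", "email_announcement", "chat"],
    "decision": ["meeting_notes", "thread_conclusion", "email_confirmation", "chat"],
    "status": ["task_tracker", "recent_chat", "status_doc", "email_update"],
}


def authority(source_kind, query_type):
    """Map rank position to (0, 1]; unlisted sources or types score 0.0."""
    order = HIERARCHY.get(query_type, [])
    if source_kind not in order:
        return 0.0
    # Assumption: linear spacing, so four tiers score 1.0, 0.75, 0.5, 0.25.
    return (len(order) - order.index(source_kind)) / len(order)
```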

## Handling Ambiguity

When a query is genuinely ambiguous, ask one focused clarifying question rather than guessing:

```
Ambiguous: "search for the migration"
→ "I found references to a few migrations. Are you looking for:
   1. The database migration (Project Phoenix)
   2. The cloud migration (AWS → GCP)
   3. The email migration (Exchange → O365)"
```

Only ask for clarification when:
- There are genuinely distinct interpretations that would produce very different results
- The ambiguity would significantly affect which sources to search

Do NOT ask for clarification when:
- The query is clear enough to produce useful results
- Minor ambiguity can be resolved by returning results from multiple interpretations
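
One way to make "genuinely distinct" concrete is to measure overlap between interpretations. This sketch uses Jaccard similarity with a 0.3 threshold and treats either trigger (different results or different sources) as sufficient; all three choices are assumptions.

```python
from itertools import combinations


def jaccard(a: set, b: set) -> float:
    """Shared items divided by total distinct items (1.0 if both are empty)."""
    union = a | b
    return len(a & b) / len(union) if union else 1.0


def should_clarify(interpretations, threshold=0.3):
    """Ask only if some pair of interpretations barely overlaps.

    Assumption: each interpretation is a dict with a set of preliminary
    result IDs ("results") and a set of source names ("sources").
    The 0.3 threshold is an arbitrary illustrative value.
    """
    return any(
        jaccard(x["results"], y["results"]) < threshold
        or jaccard(x["sources"], y["sources"]) < threshold
        for x, y in combinations(interpretations, 2)
    )
```

A single interpretation never triggers a question, and heavily overlapping ones are simply returned together.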

## Fallback Strategies

When a source is unavailable, rate limited, or returns no results:

1. **Source unavailable**: Skip it, search remaining sources, note the gap
2. **No results from a source**: Try broader query terms, remove date filters, try alternate keywords
3. **All sources return nothing**: Suggest query modifications to the user
4. **Rate limited**: Note the limitation, return results from other sources, suggest retrying later
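
The four cases can be sketched as a per-source handler plus a final check. The exception classes and function names are hypothetical stand-ins for whatever errors a connector actually reports.

```python
class SourceUnavailable(Exception):
    """Hypothetical: the connector cannot be reached."""


class RateLimited(Exception):
    """Hypothetical: the connector refused the request for now."""


def search_one(name, search, queries):
    """Try queries from narrowest to broadest; return (hits, note)."""
    try:
        for query in queries:
            hits = search(query)
            if hits:
                return hits, None
    except SourceUnavailable:
        return [], f"{name}: unavailable, skipped"
    except RateLimited:
        return [], f"{name}: rate limited, retry later"
    return [], f"{name}: no results after broadening"


def summarize(outcomes):
    """Combine per-source outcomes and flag the case where all are empty."""
    results = [hit for hits, _ in outcomes for hit in hits]
    notes = [note for _, note in outcomes if note]
    if not results:
        notes.append("no results from any source: suggest rephrasing the query")
    return results, notes
```

Because `search_one` handles a single source and converts failures into notes, it can run concurrently for every source without one failure hiding the others' results.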

### Query Broadening

If initial queries return too few results, broaden them step by step:
```
Original: "PostgreSQL migration Q2 timeline decision"
Broader:  "PostgreSQL migration"
Broader:  "database migration"
Broadest: "migration"
```

Remove constraints in this order:
1. Date filters (search all time)
2. Source/location filters
3. Less important keywords
4. Everything except the core entity/topic terms
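
The removal order can be sketched as a ladder of queries. This assumes `extra` keywords are listed from most to least important and that three hits count as enough; it only drops terms and does not generalize them (e.g. "PostgreSQL" to "database").

```python
def broadening_ladder(core, extra, location, dates):
    """Return queries from most to least constrained, without duplicates."""
    steps = [
        core + extra + location + dates,  # original query
        core + extra + location,          # date filters removed
        core + extra,                     # source/location filters removed
    ]
    # Drop the least important keyword each time, ending at the core terms.
    # Assumption: extra is ordered from most to least important.
    for n in range(len(extra) - 1, -1, -1):
        steps.append(core + extra[:n])
    # dict.fromkeys removes repeats (e.g. no date filter) and keeps order.
    return list(dict.fromkeys(" ".join(step) for step in steps))


def search_until_enough(search, ladder, min_results=3):
    """Stop at the first query with enough hits; 3 is an arbitrary threshold."""
    hits = []
    for query in ladder:
        hits = search(query)
        if len(hits) >= min_results:
            break
    return hits
```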

## Parallel Execution

Always execute searches across sources in parallel, never sequentially. The total search time should be roughly equal to the slowest single source, not the sum of all sources.

```
[User query]
     ↓ decompose
[~~chat query] [~~email query] [~~cloud storage query] [~~knowledge base query] [~~project tracker query]
     ↓                ↓                   ↓                       ↓                         ↓
  (parallel execution)
     ↓
[Merge + Rank + Deduplicate]
     ↓
[Synthesized answer]
```
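
A minimal sketch of the fan-out and merge steps using `asyncio`, assuming each connector is an async function that returns scored hits. The 10-second timeout, deduplicating by `url`, and the stub connectors are illustrative assumptions.

```python
import asyncio


async def search_all(connectors, queries, timeout=10.0):
    """Run one query per source concurrently; return (ranked hits, gaps)."""
    names = list(queries)
    calls = [asyncio.wait_for(connectors[n](queries[n]), timeout) for n in names]
    # return_exceptions=True keeps one failing source from aborting the rest.
    outcomes = await asyncio.gather(*calls, return_exceptions=True)

    best, gaps = {}, []
    for name, outcome in zip(names, outcomes):
        if isinstance(outcome, BaseException):
            gaps.append(name)
            continue
        for hit in outcome:
            # Assumption: same URL means same item; keep the higher score.
            seen = best.get(hit["url"])
            if seen is None or hit["score"] > seen["score"]:
                best[hit["url"]] = hit
    ranked = sorted(best.values(), key=lambda h: h["score"], reverse=True)
    return ranked, gaps


# Hypothetical stub connectors.
async def chat(query):
    await asyncio.sleep(0.01)
    return [{"url": "a", "score": 0.4}, {"url": "b", "score": 0.7}]


async def wiki(query):
    await asyncio.sleep(0.01)
    return [{"url": "a", "score": 0.9}]


async def email(query):
    raise ConnectionError("source unavailable")


connectors = {"chat": chat, "wiki": wiki, "email": email}
ranked, gaps = asyncio.run(search_all(connectors, {n: "migration" for n in connectors}))
```

The per-source timeout bounds how long the slowest source can delay the answer, and `gaps` lists the sources to mention as missing.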
