---
name: search
description: Search across all connected sources in one query. Trigger with "find that doc about...", "what did we decide on...", "where was the conversation about...", or when looking for a decision, document, or discussion that could live in chat, email, cloud storage, or a project tracker.
argument-hint: "<query>"
---

# Search Command

> If you see unfamiliar placeholders or need to check which tools are connected, see [CONNECTORS.md](../../CONNECTORS.md).

Search across all connected MCP sources in a single query. Decompose the user's question into per-source sub-queries, run them in parallel, and synthesize the results into one answer.

## Instructions

### 1. Check Available Sources

Before searching, inspect the tool list to determine which MCP sources are connected. Common sources:

- **~~chat** — chat platform tools
- **~~email** — email tools
- **~~cloud storage** — cloud storage tools
- **~~project tracker** — project tracking tools
- **~~CRM** — CRM tools
- **~~knowledge base** — knowledge base tools

If no MCP sources are connected, skip the search and reply with:
```
To search across your tools, you'll need to connect at least one source.
Check your MCP settings to add ~~chat, ~~email, ~~cloud storage, or other tools.

Supported sources: ~~chat, ~~email, ~~cloud storage, ~~project tracker, ~~CRM, ~~knowledge base,
and any other MCP-connected service.
```
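
One possible way to run this check is to group tool names by category. This is a minimal sketch, assuming the input holds only MCP tool names written as underscore-separated words. The keyword map, the tool names, and `detect_sources` are hypothetical.

```python
# Hypothetical keywords: real tool names depend on the connected MCP servers.
SOURCE_KEYWORDS = {
    "chat": {"chat", "channel"},
    "email": {"email", "mail"},
    "cloud storage": {"file", "drive"},
    "project tracker": {"task", "issue"},
    "CRM": {"crm"},
    "knowledge base": {"wiki", "kb"},
}


def detect_sources(tool_names):
    """Group MCP tool names by source category (hypothetical helper)."""
    found = {}
    for name in tool_names:
        tokens = set(name.lower().split("_"))  # assumes underscore-separated names
        for source, keywords in SOURCE_KEYWORDS.items():
            if tokens & keywords:
                found.setdefault(source, []).append(name)
                break  # first matching category wins
        else:
            # Any other MCP-connected service is still searchable.
            found.setdefault("other", []).append(name)
    return found


sources = detect_sources(["chat_search", "email_search", "calendar_list"])
```

An empty result corresponds to the "no sources connected" case.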

### 2. Parse the User's Query

Analyze the search query to identify:

- **Intent**: What is the user looking for? (a decision, a document, a person, a status update, a conversation)
- **Entities**: People, projects, teams, tools mentioned
- **Time constraints**: Recency signals ("this week", "last month", specific dates)
- **Source hints**: References to specific tools ("in ~~chat", "that email", "the doc")
- **Filters**: Explicit filters written in the query:
  - `from:` — Filter by sender/author
  - `in:` — Filter by channel, folder, or location
  - `after:` — Only results after this date
  - `before:` — Only results before this date
  - `type:` — Filter by content type (message, email, doc, thread, file)
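
The filter extraction can be sketched as a regular expression that separates the five filter keys from the free text. `parse_query` is a hypothetical helper: it reads each value as a single non-space run, keeps the last value of a repeated key, and does not cover intent, entities, or relative dates such as "last month".

```python
import re

# A filter starts at a word boundary set by whitespace, so "login:x" is not read as "in:x".
FILTER_RE = re.compile(r'(?<!\S)(from|in|after|before|type):(\S+)')


def parse_query(query):
    """Return (free_text, filters) for a raw query (hypothetical helper)."""
    filters = {}
    for key, value in FILTER_RE.findall(query):
        filters[key] = value  # a repeated key keeps its last value
    # Remove the filters and collapse leftover whitespace.
    text = " ".join(FILTER_RE.sub(" ", query).split())
    return text, filters


text, filters = parse_query('pricing decision from:alice in:planning after:2024-01-01')
# text    -> "pricing decision"
# filters -> {"from": "alice", "in": "planning", "after": "2024-01-01"}
```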

### 3. Decompose into Sub-Queries

For each available source, create a targeted sub-query using that source's native search syntax:

**~~chat:**
- Use the connected chat platform's search and read tools
- Translate filters: `from:` maps to sender, `in:` maps to channel/room, `after:`/`before:` map to time range filters
- Use natural language queries (semantic search) for conceptual questions
- Use keyword queries for exact matches

**~~email:**
- Use available email search tools
- Translate filters: `from:` maps to sender, `after:`/`before:` map to time range filters
- Map `type:` to an attachment filter or a subject-line search, whichever fits the requested type

**~~cloud storage:**
- Use available file search tools
- Translate the query into file query syntax: name contains, full text contains, modified date, file type
- Search both file names and file content

**~~project tracker:**
- Use available task search or typeahead tools
- Map the query to task text search plus assignee, date, and project filters

**~~CRM:**
- Use available CRM query tools
- Search across Account, Contact, Opportunity, and other relevant objects

**~~knowledge base:**
- Use semantic search for conceptual questions
- Use keyword search for exact matches
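
The per-source translation above can be sketched as a lookup table from filter keys to native parameters. Every parameter name below (`sender`, `channel`, `modified_after`, and so on) is a hypothetical stand-in, since the real names depend on each connected tool.

```python
# Hypothetical parameter names: replace with each connected tool's real ones.
FILTER_MAP = {
    "chat": {"from": "sender", "in": "channel", "after": "start", "before": "end"},
    "email": {"from": "sender", "after": "start", "before": "end"},
    "cloud storage": {
        "in": "folder",
        "after": "modified_after",
        "before": "modified_before",
        "type": "file_type",
    },
}


def build_subquery(source, text, filters):
    """Return (params, unsupported) for one source (hypothetical helper)."""
    mapping = FILTER_MAP.get(source, {})  # unknown sources get text search only
    params, unsupported = {"query": text}, {}
    for key, value in filters.items():
        if key in mapping:
            params[mapping[key]] = value
        else:
            unsupported[key] = value  # kept instead of silently dropped
    return params, unsupported


params, leftover = build_subquery("email", "pricing", {"from": "alice", "in": "sales"})
# params   -> {"query": "pricing", "sender": "alice"}
# leftover -> {"in": "sales"}
```

Returning the unsupported filters separately leaves room to apply them to the results afterward, so the user's filter is still respected on sources that cannot express it.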

### 4. Execute Searches in Parallel

Run all sub-queries simultaneously across available sources. Do not wait for one source before searching another.

For each source:
- Execute the translated query
- Capture results with metadata (timestamps, authors, links, source type)
- Record any failure or error so it can be reported, and do not let it block the other sources
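
A minimal sketch of concurrent execution with failure isolation, using `asyncio.gather(..., return_exceptions=True)`. The two search functions are hypothetical stand-ins for real tool calls, and the per-source timeout is an added assumption.

```python
import asyncio


async def search_all(searches, timeout=10.0):
    """Run {source: coroutine} concurrently; return (results, failed)."""
    names = list(searches)
    # Assumption: a slow source is treated as failed after `timeout` seconds.
    outcomes = await asyncio.gather(
        *(asyncio.wait_for(searches[name], timeout) for name in names),
        return_exceptions=True,  # errors come back as values instead of propagating
    )
    results, failed = {}, {}
    for name, outcome in zip(names, outcomes):  # gather preserves input order
        if isinstance(outcome, BaseException):
            failed[name] = outcome
        else:
            results[name] = outcome
    return results, failed


async def fake_chat_search(query):  # hypothetical stand-in that succeeds
    await asyncio.sleep(0.01)
    return [{"text": f"thread about {query}", "source": "chat"}]


async def fake_email_search(query):  # hypothetical stand-in that fails
    raise ConnectionError("email unreachable")


results, failed = asyncio.run(
    search_all({"chat": fake_chat_search("pricing"), "email": fake_email_search("pricing")})
)
```

Here the chat results survive the email error, and `failed` keeps the source names needed for the partial-results note.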

### 5. Rank and Deduplicate Results

**Deduplication:**
- Identify information that appears in more than one source (e.g., a decision discussed in ~~chat AND confirmed via ~~email)
- Group related results together rather than showing duplicates
- Lead each group with the most authoritative or complete version
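
One simple way to approximate these rules is greedy grouping by word overlap (Jaccard similarity). The technique, the 0.6 threshold, and the `text`/`authority` fields are assumptions for illustration; paraphrased duplicates would likely need semantic comparison instead.

```python
import re


def words(text):
    """Lowercased set of word tokens."""
    return set(re.findall(r"\w+", text.lower()))


def jaccard(a, b):
    """Size of the intersection over size of the union (0.0 for two empty sets)."""
    return len(a & b) / len(a | b) if a or b else 0.0


def deduplicate(results, threshold=0.6):  # threshold is an assumed value
    # Best first (authority, then length as a proxy for completeness),
    # so the strongest version becomes the primary of its group.
    ordered = sorted(results, key=lambda r: (r["authority"], len(r["text"])), reverse=True)
    groups = []
    for result in ordered:
        for group in groups:
            if jaccard(words(result["text"]), words(group["primary"]["text"])) >= threshold:
                group["related"].append(result)
                break
        else:
            groups.append({"primary": result, "related": []})
    return groups


# Hypothetical results; a higher authority value means a more authoritative source.
groups = deduplicate([
    {"source": "chat", "authority": 1, "text": "we will ship the beta on March 3"},
    {"source": "email", "authority": 2, "text": "Confirmed: we will ship the beta on March 3"},
    {"source": "chat", "authority": 1, "text": "budget review moved"},
])
```

The duplicate chat message stays attached as a related item, so it can still be cited as a source.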

**Ranking factors:**
- **Relevance**: How well does the result match the query intent?
- **Freshness**: More recent results rank higher for status/decision queries
- **Authority**: Official docs > wiki > chat messages for factual questions; conversations > docs for "what did we discuss" queries
- **Completeness**: Results with more context rank higher
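
The four factors could be combined as a weighted sum, with the per-query-type weights from the search-strategy skill, which scores keyword match, freshness, authority, and completeness. This is a sketch only: the authority values and field names are placeholders, and `keyword_match`, `freshness`, and `completeness` are taken to be scores between 0 and 1.

```python
# Placeholder values that follow the orderings above:
# docs > wiki > chat for factual questions, conversations > docs for discussions.
AUTHORITY = {
    "factual": {"doc": 1.0, "wiki": 0.6, "chat": 0.3},
    "discussion": {"chat": 1.0, "doc": 0.5},
}

# Weights by query type, from the search-strategy skill.
WEIGHTS = {
    "decision": {"keyword_match": 0.3, "freshness": 0.3, "authority": 0.2, "completeness": 0.2},
    "status": {"keyword_match": 0.2, "freshness": 0.4, "authority": 0.1, "completeness": 0.3},
    "document": {"keyword_match": 0.4, "freshness": 0.2, "authority": 0.3, "completeness": 0.1},
    "factual": {"keyword_match": 0.3, "freshness": 0.1, "authority": 0.4, "completeness": 0.2},
}


def score(result, query_type, mode):
    """Weighted sum of the four ranking factors."""
    weights = WEIGHTS[query_type]
    return (
        weights["keyword_match"] * result["keyword_match"]
        + weights["freshness"] * result["freshness"]
        + weights["authority"] * AUTHORITY[mode].get(result["kind"], 0.0)
        + weights["completeness"] * result["completeness"]
    )


def rank(results, query_type, mode):
    """Sort results from highest to lowest score."""
    return sorted(results, key=lambda r: score(r, query_type, mode), reverse=True)


# Hypothetical results that differ only in kind.
candidates = [
    {"kind": "chat", "keyword_match": 0.8, "freshness": 0.8, "completeness": 0.5},
    {"kind": "doc", "keyword_match": 0.8, "freshness": 0.8, "completeness": 0.5},
]
factual_order = [r["kind"] for r in rank(candidates, "factual", "factual")]         # ["doc", "chat"]
discussion_order = [r["kind"] for r in rank(candidates, "decision", "discussion")]  # ["chat", "doc"]
```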

### 6. Present Unified Results

Format the response as a synthesized answer, not a raw list of results:

**For factual/decision queries:**
```
[Direct answer to the question]

Sources:
- [Source 1: brief description] (~~chat, #channel, date)
- [Source 2: brief description] (~~email, from person, date)
- [Source 3: brief description] (~~cloud storage, doc name, last modified)
```

**For exploratory queries ("what do we know about X"):**
```
[Synthesized summary combining information from all sources]

Found across:
- ~~chat: X relevant messages in Y channels
- ~~email: X relevant threads
- ~~cloud storage: X related documents
- [Other sources as applicable]

Key sources:
- [Most important source with link/reference]
- [Second most important source]
```

**For "find" queries (looking for a specific thing):**
```
[The thing they're looking for, with direct reference]

Also found:
- [Related items from other sources]
```
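
A rough sketch of choosing among the three formats and filling in the factual/decision one. The prefix heuristic, helper names, field names, and sample values are hypothetical; in practice the intent identified while parsing the query is a better signal than the opening words.

```python
def pick_format(query):
    """Guess the response format from the opening words (assumed heuristic)."""
    q = query.lower().lstrip()
    if q.startswith("what do we know"):
        return "exploratory"
    if q.startswith(("find", "where")):
        return "find"
    return "factual"


def render_factual(answer, sources):
    """Direct answer first, then one attributed line per source."""
    lines = [answer, "", "Sources:"]
    for s in sources:  # field names are hypothetical
        lines.append(f"- {s['description']} ({s['source']}, {s['location']}, {s['date']})")
    return "\n".join(lines)


# Hypothetical sample data.
reply = render_factual(
    "The beta ships on March 3.",
    [{"description": "Launch thread", "source": "~~chat", "location": "#launch", "date": "Feb 20"}],
)
```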

### 7. Handle Edge Cases

**Ambiguous queries:**
If the query could mean multiple things, ask one clarifying question before searching:
```
"API redesign" could refer to a few things. Are you looking for:
1. The REST API v2 redesign (Project Aurora)
2. The internal SDK API changes
3. Something else?
```

**No results:**
```
I couldn't find anything matching "[query]" across [list of sources searched].

Try:
- Broader terms (e.g., "database" instead of "PostgreSQL migration")
- Different time range (currently searching [time range])
- Checking if the relevant source is connected (currently searching: [sources])
```

**Partial results (some sources failed):**
```
[Results from successful sources]

Note: I couldn't reach [failed source(s)] during this search.
Results above are from [successful sources] only.
```
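
The no-results and partial-results cases can occur together, so one way to handle them is to build the body first and append the failure note separately. In this sketch `finalize` and its inputs are hypothetical, the "Try:" suggestions are omitted for brevity, and the wording for the case where every source fails is an assumption.

```python
def finalize(query, results, failed):
    """results: {source: [result lines]} for reachable sources; failed: unreachable names."""
    reached, missed = ", ".join(results), ", ".join(failed)
    if not results:
        # Assumption: when nothing was searched, report the failure, not "no matches".
        return f"I couldn't reach {missed} during this search."
    hits = [hit for source_hits in results.values() for hit in source_hits]
    if hits:
        body = "\n".join(hits)
    else:
        body = f"I couldn't find anything matching \"{query}\" across {reached}."
    if failed:
        body += (
            f"\n\nNote: I couldn't reach {missed} during this search."
            f"\nResults above are from {reached} only."
        )
    return body


# Hypothetical inputs: chat answered, email was unreachable.
partial = finalize("pricing", {"~~chat": ["Pricing thread"]}, ["~~email"])
```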

## Notes

- Always search multiple sources in parallel, never sequentially
- Synthesize results into answers; do not just list raw search results
- Include source attribution so users can dig deeper
- Respect the user's filters and translate them into each source's native syntax
- When a query mentions a specific person, search for their messages/docs/mentions across all sources
- For time-sensitive queries, prioritize recency in ranking
- If only one source is connected, still run the search and return results from that source
