---
name: source-management
description: Manages connected MCP sources for enterprise search. Detects available sources, guides users to connect new ones, orders sources by priority, and handles rate limits.
user-invocable: false
---

# Source Management

> If you see unfamiliar placeholders or need to check which tools are connected, see [CONNECTORS.md](../../CONNECTORS.md).

This skill detects which sources are available, helps users connect new ones, and manages how sources are queried.

## Checking Available Sources

Determine which MCP sources are connected by checking available tools. Each source corresponds to a set of MCP tools:

| Source | Key capabilities |
|--------|-----------------|
| **~~chat** | Search messages, read channels and threads |
| **~~email** | Search messages, read individual emails |
| **~~cloud storage** | Search files, fetch document contents |
| **~~project tracker** | Search tasks, typeahead search |
| **~~CRM** | Query records (accounts, contacts, opportunities) |
| **~~knowledge base** | Semantic search, keyword search |

If any available tool carries a source's prefix, that source is connected and searchable.
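
The prefix check can be sketched as follows. The prefixes and tool names here are hypothetical; the real ones depend on which MCP servers are configured.

```python
# Assumption: hypothetical prefixes, one per source category.
SOURCE_PREFIXES = {
    "~~chat": "chat_",
    "~~email": "email_",
    "~~cloud storage": "storage_",
    "~~project tracker": "tracker_",
    "~~CRM": "crm_",
    "~~knowledge base": "kb_",
}


def connected_sources(tool_names: list[str]) -> list[str]:
    """Return the sources that expose at least one tool, in table order."""
    return [
        source
        for source, prefix in SOURCE_PREFIXES.items()
        if any(name.startswith(prefix) for name in tool_names)
    ]


# Hypothetical tool names for illustration.
tools = ["chat_search_messages", "chat_read_thread", "crm_query_records"]
print(connected_sources(tools))  # ['~~chat', '~~CRM']
```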

## Guiding Users to Connect Sources

When a user searches but has few or no sources connected:

```
You currently have [N] source(s) connected: [list].

To expand your search, you can connect additional sources in your MCP settings:
- ~~chat — messages, threads, channels
- ~~email — emails, conversations, attachments
- ~~cloud storage — docs, sheets, slides
- ~~project tracker — tasks, projects, milestones
- ~~CRM — accounts, contacts, opportunities
- ~~knowledge base — wiki pages, knowledge base articles

The more sources you connect, the more complete your search results.
```
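
One way to fill in this template, as a minimal sketch: `connection_prompt` is a hypothetical helper, and suggesting only the sources that are still missing is an assumption rather than something the template requires.

```python
SOURCE_CONTENTS = {
    "~~chat": "messages, threads, channels",
    "~~email": "emails, conversations, attachments",
    "~~cloud storage": "docs, sheets, slides",
    "~~project tracker": "tasks, projects, milestones",
    "~~CRM": "accounts, contacts, opportunities",
    "~~knowledge base": "wiki pages, knowledge base articles",
}


def connection_prompt(connected: list[str]) -> str:
    """Hypothetical helper: build the message from the connected sources."""
    listed = ", ".join(connected) if connected else "none"
    lines = [f"You currently have {len(connected)} source(s) connected: {listed}."]
    # Assumption: suggest only sources the user has not connected yet.
    missing = [s for s in SOURCE_CONTENTS if s not in connected]
    if missing:
        lines.append("")
        lines.append(
            "To expand your search, you can connect additional sources "
            "in your MCP settings:"
        )
        lines.extend(f"- {s}: {SOURCE_CONTENTS[s]}" for s in missing)
        lines.append("")
        lines.append(
            "The more sources you connect, the more complete your search results."
        )
    return "\n".join(lines)


print(connection_prompt(["~~chat"]))
```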

When a user asks about a specific tool that is not connected:

```
[Tool name] isn't currently connected. To add it:
1. Open your MCP settings
2. Add the [tool] MCP server configuration
3. Authenticate when prompted

Once connected, it will be automatically included in future searches.
```

## Source Priority Ordering

Different query types favor different sources. Use these priorities to weight results, not to skip sources.

### By Query Type

**Decision queries** ("What did we decide..."):
```
1. ~~chat (conversations where decisions happen)
2. ~~email (decision confirmations, announcements)
3. ~~cloud storage (meeting notes, decision logs)
4. ~~knowledge base (if decisions are documented)
5. ~~project tracker (if decisions are captured in tasks)
```

**Status queries** ("What's the status of..."):
```
1. ~~project tracker (authoritative status)
2. ~~chat (real-time discussion)
3. ~~cloud storage (status docs, reports)
4. ~~email (status update emails)
5. ~~knowledge base (project pages)
```

**Document queries** ("Where's the doc for..."):
```
1. ~~cloud storage (primary doc storage)
2. ~~knowledge base (wiki pages, articles)
3. ~~email (docs shared via email)
4. ~~chat (docs shared in channels)
5. ~~project tracker (docs linked to tasks)
```

**People queries** ("Who works on..." / "Who knows about..."):
```
1. ~~chat (message authors, channel members)
2. ~~project tracker (task assignees)
3. ~~cloud storage (doc authors, collaborators)
4. ~~CRM (account owners, contacts)
5. ~~email (email participants)
```

**Factual/Policy queries** ("What's our policy on..."):
```
1. ~~knowledge base (official documentation)
2. ~~cloud storage (policy docs, handbooks)
3. ~~email (policy announcements)
4. ~~chat (policy discussions)
```
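
Choosing a priority list requires identifying the query type first. A minimal keyword sketch is shown here; the patterns, their order, and the `general` fallback label are assumptions, and judging intent from the full question will usually be more accurate.

```python
import re

# Assumption: hypothetical patterns; the first match wins, so order matters.
QUERY_PATTERNS = [
    ("decision", r"\bdecide|\bdecision"),
    ("status", r"\bstatus\b"),
    ("document", r"\bdocs?\b|\bdocuments?\b"),
    ("people", r"^who\b"),
    ("policy", r"\bpolicy\b"),
]


def classify_query(query: str) -> str:
    """Return the first matching query type, or 'general' if none match."""
    text = query.strip().lower()
    for query_type, pattern in QUERY_PATTERNS:
        if re.search(pattern, text):
            return query_type
    return "general"


print(classify_query("What did we decide about pricing?"))  # decision
print(classify_query("Who knows about billing?"))  # people
```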

### Default Priority (General Queries)

When query type is unclear:
```
1. ~~chat (highest volume, most real-time)
2. ~~email (formal communications)
3. ~~cloud storage (documents and files)
4. ~~knowledge base (structured knowledge)
5. ~~project tracker (work items)
6. ~~CRM (customer data)
```
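
To show how a priority list can weight results without dropping any source, here is a minimal sketch. The relevance scores, the decay formula, and the `0.1` factor are assumptions; only the status list is spelled out, and any other query type falls back to the default order.

```python
DEFAULT_PRIORITY = [
    "~~chat", "~~email", "~~cloud storage",
    "~~knowledge base", "~~project tracker", "~~CRM",
]
PRIORITIES = {
    "status": [
        "~~project tracker", "~~chat", "~~cloud storage",
        "~~email", "~~knowledge base",
    ],
}


def source_weight(source: str, query_type: str) -> float:
    """Weight in (0, 1]; unlisted sources rank last but are never zeroed."""
    order = PRIORITIES.get(query_type, DEFAULT_PRIORITY)
    rank = order.index(source) if source in order else len(order)
    return 1 / (1 + 0.1 * rank)  # Assumption: illustrative decay rate.


def rank_results(results: list[dict], query_type: str) -> list[dict]:
    """Sort by relevance score times source weight, highest first."""
    return sorted(
        results,
        key=lambda r: r["score"] * source_weight(r["source"], query_type),
        reverse=True,
    )


# Hypothetical relevance scores for illustration.
hits = [
    {"source": "~~chat", "score": 0.80},
    {"source": "~~project tracker", "score": 0.75},
    {"source": "~~CRM", "score": 0.70},
]
print([h["source"] for h in rank_results(hits, "status")])
# ['~~project tracker', '~~chat', '~~CRM']
```

A gentle decay lets a highly relevant hit from a low-priority source still outrank a weak hit from a high-priority one.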

## Rate Limiting Awareness

MCP sources may have rate limits. Handle them gracefully:

### Detection

Rate limiting typically shows up as:
- HTTP 429 (Too Many Requests) status codes
- Error messages mentioning "rate limit", "too many requests", or "quota exceeded"
- Throttled or delayed responses
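
These signals can be checked in order of reliability. In this sketch the function name, the return labels, and the 30-second threshold are assumptions, and a slow response is treated as weaker evidence because it can have other causes.

```python
from typing import Optional

RATE_LIMIT_PHRASES = ("rate limit", "too many requests", "quota exceeded")
SLOW_RESPONSE_SECONDS = 30.0  # Assumption: illustrative threshold.


def classify_response(
    status: Optional[int], message: str = "", elapsed_seconds: float = 0.0
) -> str:
    """Hypothetical helper: label a response by its rate limit signals."""
    if status == 429:
        return "rate_limited"
    text = message.lower()
    if any(phrase in text for phrase in RATE_LIMIT_PHRASES):
        return "rate_limited"
    if elapsed_seconds > SLOW_RESPONSE_SECONDS:
        return "possibly_throttled"
    return "ok"


print(classify_response(None, "Quota exceeded for today"))  # rate_limited
```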

### Handling

When a source is rate limited:

1. **Do not retry immediately**: wait for the limit to reset
2. **Continue with other sources**: do not block the entire search
3. **Inform the user**:
   ```
   Note: [Source] is temporarily rate limited. Results below are from
   [other sources]. You can retry in a few minutes to include [source].
   ```
4. **For digests**: if the limit hits mid-scan, report which time range was covered before it hit
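
The first three steps can be sketched as a loop that isolates each source's failure. The `RateLimited` exception and the stub search functions are hypothetical stand-ins for real MCP tool calls.

```python
from typing import Callable


class RateLimited(Exception):
    """Hypothetical: raised when a source reports a rate limit."""


def search_all(
    searchers: dict[str, Callable[[str], list[str]]], query: str
) -> tuple[list[str], list[str]]:
    """Query each source once; return (results, notes for the user)."""
    results, searched, limited = [], [], []
    for source, search in searchers.items():
        try:
            results.extend(search(query))
            searched.append(source)
        except RateLimited:
            limited.append(source)  # No retry: move on to the next source.
    others = ", ".join(searched) or "no other sources"
    notes = [
        f"Note: {s} is temporarily rate limited. Results below are from "
        f"{others}. You can retry in a few minutes to include {s}."
        for s in limited
    ]
    return results, notes


def limited_search(query: str) -> list[str]:
    raise RateLimited  # Hypothetical stub for a throttled source.


results, notes = search_all(
    {"~~email": limited_search, "~~chat": lambda q: [f"chat hit: {q}"]},
    "roadmap",
)
print(results)  # ['chat hit: roadmap']
```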

### Prevention

- Avoid unnecessary API calls: before querying a source, check whether it is likely to hold relevant results
- Prefer targeted queries to broad scans
- For digests, batch requests where the API supports it
- If a search was just run, reuse its results instead of re-running the same query
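
One way to avoid repeating a recent query is a time-to-live (TTL) cache keyed on source and query. This is a minimal sketch; the `SearchCache` class, the 60-second default, and the query normalization are assumptions.

```python
import time
from typing import Callable


class SearchCache:
    """Hypothetical TTL cache for per-source search results."""

    def __init__(
        self,
        ttl_seconds: float = 60.0,  # Assumption: illustrative default.
        clock: Callable[[], float] = time.monotonic,
    ):
        self.ttl_seconds = ttl_seconds
        self.clock = clock
        self._entries: dict[tuple[str, str], tuple[float, list[str]]] = {}

    def get_or_search(
        self, source: str, query: str, search: Callable[[str], list[str]]
    ) -> list[str]:
        # Ignore case and surrounding whitespace when matching queries.
        key = (source, query.strip().lower())
        now = self.clock()
        entry = self._entries.get(key)
        if entry is not None and now - entry[0] < self.ttl_seconds:
            return entry[1]  # Fresh entry: no API call.
        results = search(query)
        self._entries[key] = (now, results)
        return results


calls = []


def fake_search(query: str) -> list[str]:
    calls.append(query)  # Hypothetical stub that records each API call.
    return [f"hit: {query}"]


cache = SearchCache()
cache.get_or_search("~~chat", "Roadmap", fake_search)
cache.get_or_search("~~chat", "roadmap ", fake_search)
print(len(calls))  # 1
```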

## Source Health

Track source availability during a session:

```
Source Status:
  ~~chat:             ✓ Available
  ~~email:            ✓ Available
  ~~cloud storage:    ✓ Available
  ~~project tracker:  ✗ Not connected
  ~~CRM:              ✗ Not connected
  ~~knowledge base:   ⚠ Rate limited (retry in 2 min)
```

When reporting search results, include which sources were searched so the user knows the scope of the answer.
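
A minimal sketch of turning tracked health into a scope statement; the `Health` enum, the `scope_line` helper, and the wording of the output are assumptions.

```python
from enum import Enum


class Health(Enum):
    """Hypothetical: the three states shown in the status report."""

    AVAILABLE = "available"
    NOT_CONNECTED = "not connected"
    RATE_LIMITED = "rate limited"


def scope_line(health: dict[str, Health]) -> str:
    """List searched sources, then skipped sources with the reason."""
    searched = [s for s, h in health.items() if h is Health.AVAILABLE]
    skipped = [
        f"{s} ({h.value})" for s, h in health.items() if h is not Health.AVAILABLE
    ]
    line = "Searched: " + (", ".join(searched) or "none") + "."
    if skipped:
        line += " Not searched: " + ", ".join(skipped) + "."
    return line


session = {
    "~~chat": Health.AVAILABLE,
    "~~CRM": Health.NOT_CONNECTED,
    "~~knowledge base": Health.RATE_LIMITED,
}
print(scope_line(session))
# Searched: ~~chat. Not searched: ~~CRM (not connected), ~~knowledge base (rate limited).
```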

## Adding Custom Sources

The enterprise search plugin works with any MCP-connected source. As new MCP servers become available, add them to the `.mcp.json` configuration. The search and digest commands detect new sources from the available tools and include them automatically.

To add a new source:
1. Add the MCP server configuration to `.mcp.json`
2. Authenticate if required
3. Run a search; the new source is included automatically
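
Step 1 can be sketched as a small edit to the JSON file. This assumes `.mcp.json` keeps servers under an `mcpServers` key and that the server is reached over HTTP; the `add_source` helper, server name, and URL are hypothetical, so check the server's own documentation for the fields it needs.

```python
import json
import tempfile
from pathlib import Path


def add_source(config_path: Path, name: str, url: str) -> dict:
    """Hypothetical helper: add one server entry, keeping existing ones."""
    config = {}
    if config_path.exists():
        config = json.loads(config_path.read_text(encoding="utf-8"))
    # Assumption: servers live under "mcpServers" with type/url fields.
    servers = config.setdefault("mcpServers", {})
    if name in servers:
        raise ValueError(f"{name} is already configured")
    servers[name] = {"type": "http", "url": url}
    config_path.write_text(json.dumps(config, indent=2) + "\n", encoding="utf-8")
    return config


# Demonstrate on a temporary file so no real configuration is modified.
with tempfile.TemporaryDirectory() as tmp:
    updated = add_source(
        Path(tmp) / ".mcp.json", "example-wiki", "https://mcp.example.com/mcp"
    )
print(list(updated["mcpServers"]))  # ['example-wiki']
```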
